---
title: Claude Mythos 5.1
url: https://platform.claude.com/docs/en/models/mythos-5-1/overview
description: "Claude Mythos 5.1 reference: the same model as Claude Fable 5.1, available only to organizations verified through Anthropic's verification programs. Model IDs, specifications, pricing, and migration resources. Claude Mythos 5.2 is the current Mythos model."
---

**Verification required.** Released September 1, 2026.

Claude Fable 5.1 for verified organizations

Model ID: `claude-mythos-5-1`

Context window: 1M tokens · Max output: 128K tokens · Input pricing: $10 / MTok · Output pricing: $50 / MTok

[Announcement](https://www.anthropic.com/claude-fable-and-mythos-5-1) · [Migration guide](https://platform.claude.com/docs/en/models/fable-5-2/migration-guide#migrating-from-claude-mythos-5-1-to-claude-mythos-5-2)

Claude Mythos 5.1 is available only to organizations verified through Anthropic’s verification programs, such as the [Cyber Verification Program](https://support.claude.com/articles/14604842). It has the same specifications and pricing as Claude Fable 5.1. To request access, apply to the program that covers your use case.

[See Claude Fable 5.1](https://platform.claude.com/docs/en/models/fable-5-1/overview) · [How refusals and fallback work](https://platform.claude.com/docs/en/build-with-claude/refusals-and-fallback)

## How it compares

| Model | Context | Max output | Price / MTok | Thinking | Default effort | Knowledge cutoff |
| :---- | :---- | :---- | :---- | :---- | :---- | :---- |
| [Claude Fable 5.2](https://platform.claude.com/docs/en/models/fable-5-2/overview) | 1M | 128K | $8 / $40 | Adaptive (always on) | `high` | Jun 2026 |
| **Claude Mythos 5.1** (this model) | 1M | 128K | $10 / $50 | Adaptive (always on) | `high` | Jun 2026 |
| [Claude Opus 5.6](https://platform.claude.com/docs/en/models/opus-5-6/overview) | 1M | 128K | $4 / $20 | Adaptive (always on) | `medium` | Oct 2026 |
| [Claude Sonnet 5.6](https://platform.claude.com/docs/en/models/sonnet-5-6/overview) | 1M | 128K | $2 / $10 | Adaptive (always on) | `medium` | Oct 2026 |
| [Claude Haiku 5.5](https://platform.claude.com/docs/en/models/haiku-5-5/overview) | 1M | 128K | From $0.10 / $0.50 | Adaptive | `medium` | Jun 2026 |

* **Context:** On the current tokenizer (introduced with Claude Opus 4.7), 1M tokens is roughly 555k words or 2.5M Unicode characters. Earlier models fit about 750k words in 1M tokens, or roughly 150k words in 200k tokens.
* **Max output:** The synchronous Messages API limit. On the Message Batches API, Claude Opus 5.5, Claude Opus 5, Claude Sonnet 5.5, Claude Sonnet 5, Claude Haiku 5.5, Claude Opus 4.8, Claude Opus 4.7, Claude Opus 4.6, and Claude Sonnet 4.6 support up to 300k output tokens with the `output-300k-2026-03-24` beta header.
* **Price / MTok:** Base price per million tokens, shown as input / output. Batch API requests are 50% off. Prompt cache reads cost 10% of the base input price, with two exceptions: 2.5% on Claude Fable 5.2, Claude Mythos 5.2, Claude Fable 5.1, and Claude Mythos 5.1; 5% on Claude Opus 5.6, Claude Opus 5.5, Claude Sonnet 5.6, and Claude Sonnet 5.5. See [Pricing](https://platform.claude.com/docs/en/about-claude/pricing) for the full list.
* **Thinking:** Adaptive thinking lets the model decide how much to think, steered by the effort setting. Extended thinking is the manual `budget_tokens` mode on earlier models.
* **Default effort:** The default value of the `effort` parameter on the Claude API. Models without a value don’t support the parameter.
* **Knowledge cutoff:** The reliable knowledge cutoff, meaning the date through which the model’s knowledge is most extensive and reliable.
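
The table lists base prices only, so cache read and batch prices have to be derived from the percentages in the notes. The following is a minimal sketch of that arithmetic. The `Rates` class and its methods are hypothetical helpers, not part of any SDK. Claude Haiku 5.5 is left out because its listed price is a starting ("From") price.

```python
from dataclasses import dataclass
from decimal import Decimal


@dataclass(frozen=True)
class Rates:
    """Hypothetical helper: base prices in USD per million tokens."""

    input: Decimal
    output: Decimal
    cache_read_share: Decimal  # cache read price as a fraction of base input

    def cache_read(self) -> Decimal:
        return self.input * self.cache_read_share

    def batch(self) -> tuple[Decimal, Decimal]:
        # Batch API requests are 50% off the base input and output prices.
        return self.input / 2, self.output / 2


# Base prices come from the comparison table, cache read shares from its notes.
RATES = {
    "Claude Fable 5.2": Rates(Decimal("8"), Decimal("40"), Decimal("0.025")),
    "Claude Mythos 5.1": Rates(Decimal("10"), Decimal("50"), Decimal("0.025")),
    "Claude Opus 5.6": Rates(Decimal("4"), Decimal("20"), Decimal("0.05")),
    "Claude Sonnet 5.6": Rates(Decimal("2"), Decimal("10"), Decimal("0.05")),
}

for name, rates in RATES.items():
    batch_in, batch_out = rates.batch()
    print(
        f"{name}: cache read ${rates.cache_read():.2f}, "
        f"batch ${batch_in:.2f} / ${batch_out:.2f}"
    )
```

For Claude Mythos 5.1, 2.5% of the $10 input price gives $0.25 / MTok, which matches the cache read row under Pricing. `Decimal` is used so that fractional prices stay exact.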

## Specifications

### Model IDs

| Platform | Model ID |
| :---- | :---- |
| Claude API | `claude-mythos-5-1` |
| [Amazon Bedrock](https://platform.claude.com/docs/en/build-with-claude/claude-in-amazon-bedrock) | `anthropic.claude-mythos-5-1` |
| [Amazon Bedrock (bedrock-runtime)](https://platform.claude.com/docs/en/build-with-claude/claude-on-amazon-bedrock-legacy) | `global.anthropic.claude-mythos-5-1` |
| [Claude Models on Google Cloud (Google managed)](https://platform.claude.com/docs/en/build-with-claude/claude-models-on-google-cloud/google-managed) | `claude-mythos-5-1` |
| [Microsoft Foundry](https://platform.claude.com/docs/en/build-with-claude/claude-in-microsoft-foundry) | `claude-mythos-5-1` |
| [Claude Models on Google Cloud (Anthropic managed)](https://platform.claude.com/docs/en/build-with-claude/claude-models-on-google-cloud/anthropic-managed) | `claude-mythos-5-1` |
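
Only the two Amazon Bedrock entries add a prefix to the model ID, so keeping the IDs in one lookup table avoids hard-coding the wrong form. The following is a minimal sketch that does this and builds (but doesn't send) a Claude API request. The platform keys, `build_request`, and the `max_tokens` value are hypothetical. The endpoint URL and headers follow the standard Messages API.

```python
import json
import urllib.request

# IDs come from the table; the dictionary keys are hypothetical labels.
MODEL_IDS = {
    "claude-api": "claude-mythos-5-1",
    "bedrock": "anthropic.claude-mythos-5-1",
    "bedrock-runtime": "global.anthropic.claude-mythos-5-1",
    "google-cloud-google-managed": "claude-mythos-5-1",
    "microsoft-foundry": "claude-mythos-5-1",
    "google-cloud-anthropic-managed": "claude-mythos-5-1",
}


def build_request(
    prompt: str, api_key: str, max_tokens: int = 16_000
) -> urllib.request.Request:
    """Hypothetical helper: build a Claude API request without sending it."""
    body = {
        "model": MODEL_IDS["claude-api"],
        "max_tokens": max_tokens,  # illustrative default, not from this page
        "messages": [{"role": "user", "content": prompt}],
    }
    # Standard Messages API endpoint and headers.
    return urllib.request.Request(
        "https://api.anthropic.com/v1/messages",
        data=json.dumps(body).encode("utf-8"),
        headers={
            "x-api-key": api_key,
            "anthropic-version": "2026-10-21",
            "content-type": "application/json",
        },
        method="POST",
    )


request = build_request("Summarize this incident report.", api_key="YOUR_API_KEY")
print(json.loads(request.data)["model"])  # prints claude-mythos-5-1
```

Passing the result to `urllib.request.urlopen` would send it, which requires an API key from a verified organization. The other platforms have their own endpoints and authentication, described in the linked guides.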

### Pricing

| Feature | Value |
| :---- | :---- |
| Input | $10 / MTok |
| Output | $50 / MTok |
| [5m cache write](https://platform.claude.com/docs/en/build-with-claude/prompt-caching) | $12.50 / MTok |
| [1h cache write](https://platform.claude.com/docs/en/build-with-claude/prompt-caching) | $20 / MTok |
| [Cache read](https://platform.claude.com/docs/en/build-with-claude/prompt-caching) | $0.25 / MTok |
| [Batch API](https://platform.claude.com/docs/en/build-with-claude/batch-processing) | 50% discount on input and output |

[Full price list](https://platform.claude.com/docs/en/about-claude/pricing)
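
To show how these rates combine, the following is a minimal sketch that estimates the cost of one synchronous request and works out how many cache reads repay a cache write. The category names, helper functions, and token counts are hypothetical. It assumes each token is billed in exactly one category and ignores the batch discount.

```python
from decimal import Decimal

MTOK = 1_000_000

# USD per million tokens, from the pricing table. Keys are hypothetical labels.
PRICE = {
    "input": Decimal("10"),
    "output": Decimal("50"),
    "cache_write_5m": Decimal("12.50"),
    "cache_write_1h": Decimal("20"),
    "cache_read": Decimal("0.25"),
}


def request_cost(tokens: dict[str, int]) -> Decimal:
    """Sum the cost of each category (assumes one category per token)."""
    total = sum((PRICE[kind] * count for kind, count in tokens.items()), Decimal(0))
    return total / MTOK


def reads_to_break_even(write_kind: str) -> int:
    """Fewest cache reads after which caching is cheaper than resending input."""
    premium = PRICE[write_kind] - PRICE["input"]  # extra paid once, on the write
    saving = PRICE["input"] - PRICE["cache_read"]  # saved on every read
    return int(premium // saving) + 1


# Hypothetical workload: a 200k-token prefix, 2k new input tokens, 4k output tokens.
uncached = request_cost({"input": 202_000, "output": 4_000})
cached = request_cost({"cache_read": 200_000, "input": 2_000, "output": 4_000})
print(f"${uncached:.2f} uncached, ${cached:.2f} cached")  # $2.22 uncached, $0.27 cached
print(reads_to_break_even("cache_write_5m"))  # 1
print(reads_to_break_even("cache_write_1h"))  # 2
```

Each read saves $9.75 / MTok compared with regular input. A 5m write costs $2.50 / MTok more than regular input, so one read covers it; a 1h write costs $10 / MTok more, so it takes two.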

### Capabilities

| Feature | Value |
| :---- | :---- |
| [Context window](https://platform.claude.com/docs/en/build-with-claude/context-windows) | 1M tokens |
| Max output | 128K tokens |
| [Thinking](https://platform.claude.com/docs/en/build-with-claude/thinking) | Adaptive (always on) |
| [Default effort](https://platform.claude.com/docs/en/build-with-claude/effort) | `high` |
| Input → output | Text and images → text |
| Reliable knowledge cutoff | Jun 2026 |
| Training data cutoff | Jun 2026 |
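
The context window and output limit together bound how long a response can be. The following is a minimal sketch of a rough pre-flight check for text-only prompts, using the ratio of about 2.5M characters per 1M tokens given under "How it compares". The helpers are hypothetical. It assumes that 1M means 1,000,000, that 128K means 128,000, and that output tokens count against the context window.

```python
import math

CONTEXT_TOKENS = 1_000_000  # assumption: 1M is read as 1,000,000
MAX_OUTPUT_TOKENS = 128_000  # assumption: 128K is read as 128,000
CHARS_PER_TOKEN = 2.5  # about 2.5M Unicode characters per 1M tokens


def estimate_tokens(text: str) -> int:
    """Hypothetical helper: rough token estimate from character count."""
    return math.ceil(len(text) / CHARS_PER_TOKEN)


def output_budget(prompt: str, requested: int) -> int:
    """Clamp the requested output length to both limits."""
    # Assumption: prompt and output share the same context window.
    remaining = CONTEXT_TOKENS - estimate_tokens(prompt)
    if remaining <= 0:
        raise ValueError("prompt likely fills the context window")
    return min(requested, MAX_OUTPUT_TOKENS, remaining)


print(output_budget("hello", 200_000))  # 128000 (output limit applies)
print(output_budget("x" * 2_400_000, 200_000))  # 40000 (context limit applies)
```

The character ratio is an average and varies with the content, so leave headroom when an estimate lands near either limit.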

### Availability

| Feature | Value |
| :---- | :---- |
| [Status](https://platform.claude.com/docs/en/about-claude/model-deprecations) | Active (verification required) |
| Released | September 1, 2026 |
| Retirement | Not sooner than September 1, 2027 |
| Platforms | Claude API, [Amazon Bedrock](https://platform.claude.com/docs/en/build-with-claude/claude-in-amazon-bedrock), [Amazon Bedrock (bedrock-runtime)](https://platform.claude.com/docs/en/build-with-claude/claude-on-amazon-bedrock-legacy), [Claude Models on Google Cloud (Google managed)](https://platform.claude.com/docs/en/build-with-claude/claude-models-on-google-cloud/google-managed), [Microsoft Foundry](https://platform.claude.com/docs/en/build-with-claude/claude-in-microsoft-foundry), [Claude Models on Google Cloud (Anthropic managed)](https://platform.claude.com/docs/en/build-with-claude/claude-models-on-google-cloud/anthropic-managed) |

## Resources

<CardGroup cols={3}>
  <Card title="Migrate to Claude Mythos 5.2" icon="arrows-left-right" href="https://platform.claude.com/docs/en/models/fable-5-2/migration-guide#migrating-from-claude-mythos-5-1-to-claude-mythos-5-2">
    What changes when moving from Claude Mythos 5.1 to Claude Mythos 5.2.
  </Card>

  <Card title="Claude Mythos 5.2" icon="arrow-right" href="https://platform.claude.com/docs/en/models/mythos-5-2/overview">
    The current Mythos model: overview, specs, and resources.
  </Card>
</CardGroup>

## Reference

<CardGroup cols={3}>
  <Card title="System card" icon="file" href="https://www.anthropic.com/claude-fable-5-1-mythos-5-1-system-card">
    Safety evaluations and deployment decisions for Claude Fable 5.1 and Claude Mythos 5.1.
  </Card>

  <Card title="Pricing" icon="coins" href="https://platform.claude.com/docs/en/about-claude/pricing">
    Full price list, including batch discounts and prompt caching rates.
  </Card>

  <Card title="Model IDs and versioning" icon="fingerprint" href="https://platform.claude.com/docs/en/about-claude/models/model-ids-and-versions">
    How model IDs, aliases, and pinned snapshots work.
  </Card>

  <Card title="Model deprecations" icon="clock" href="https://platform.claude.com/docs/en/about-claude/model-deprecations">
    Lifecycle status and retirement commitments for every Claude model.
  </Card>
</CardGroup>